---
name: verify
description: Build and drive the copilot-kit-ag-ui demo to verify changes end-to-end.
---

# Verifying changes to this demo

Build and drive the real server. `npm run typecheck` is CI's job; a passing typecheck is not evidence that a change works.

## Without Anthropic credentials or provisioned agents

With stub IDs, the server boots and serves everything except a live agent turn:

```sh
npm install && npm run build
ANTHROPIC_API_KEY=sk-ant-test ANTHROPIC_ENVIRONMENT_ID=env_x \
  ANTHROPIC_AGENT_ID=agent_x ANTHROPIC_AGENT_VERSION=1 PORT=8799 npm start
```
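
Probes sent before the server is listening fail for the wrong reason, so it helps to wait for it first. A minimal sketch, assuming `curl` is installed and `npm start` stays in the foreground; `wait_for_server` is a hypothetical helper, not part of the demo:

```sh
# Hypothetical helper: poll a URL about once per second until it answers,
# giving up after the number of tries in $2 (default 30).
wait_for_server() {
  url=$1
  tries=${2:-30}
  while [ "$tries" -gt 0 ]; do
    # -f treats HTTP errors as failure; -s and -o /dev/null keep it quiet.
    if curl -fs -o /dev/null "$url"; then
      return 0
    fi
    tries=$((tries - 1))
    sleep 1
  done
  echo "no response from $url" >&2
  return 1
}
```

Append `&` to the `npm start` line (or use a second terminal), then run `wait_for_server http://localhost:8799/api/copilotkit/info`.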

Probes that exercise the wiring:

- `GET :8799/` returns the built `web/dist/index.html` (there is no SPA catch-all, so unknown paths 404).
- `GET :8799/api/copilotkit/info` lists the registered agents, confirming agent ID and class registration without calling the Anthropic API.
- `POST :8799/api/copilotkit/agent/financial-assistant/run` with an AG-UI body (`{"threadId":"t1","runId":"r1","messages":[{"id":"m1","role":"user","content":"hi"}],"state":{},"tools":[],"context":[],"forwardedProps":{}}`) reaches the AG-UI adapter and fails with a 401 from Anthropic, because the API key is a stub. That 401 in the SSE `RUN_ERROR` event proves the request traveled the full path from route to SDK.
- CORS: send `OPTIONS` with an `Origin` header. With `ALLOWED_ORIGINS` set, an allowed origin is echoed back in `Access-Control-Allow-Origin`; any other origin gets no such header.
- Run `VITE_COPILOT_RUNTIME_URL=... npm run build`, then grep `web/dist/assets` for the URL to confirm it was baked in at build time.
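
The probes above can be sketched as shell functions that exit 0 on success. The function names and the `/no-such-page` path are hypothetical. The sketch also assumes that the server is on `localhost:8799`, that `/info` contains the string `financial-assistant`, that the 401 appears on the same SSE line as `RUN_ERROR`, and that CORS applies to the `/info` route:

```sh
# Assumption: the stub-ID server is listening on localhost:8799.
BASE=${BASE:-http://localhost:8799}

# All function names below are hypothetical helpers.

# Print only the HTTP status code for a path.
http_status() { curl -s -o /dev/null -w '%{http_code}' "$BASE$1"; }

# / serves index.html; an unknown path (hypothetical name) must 404.
probe_static() {
  [ "$(http_status /)" = 200 ] && [ "$(http_status /no-such-page)" = 404 ]
}

# Assumption: the agent ID appears verbatim in the /info response.
probe_info() {
  curl -s "$BASE/api/copilotkit/info" | grep -q 'financial-assistant'
}

# Assumption: RUN_ERROR and the 401 share one SSE line.
# -N disables curl's output buffering for the streamed response.
probe_run() {
  body='{"threadId":"t1","runId":"r1","messages":[{"id":"m1","role":"user","content":"hi"}],"state":{},"tools":[],"context":[],"forwardedProps":{}}'
  curl -sN --max-time 30 -X POST \
    -H 'Content-Type: application/json' -H 'Accept: text/event-stream' \
    -d "$body" "$BASE/api/copilotkit/agent/financial-assistant/run" |
    grep 'RUN_ERROR' | grep -q '401'
}

# Send a preflight from origin $1 and print the allow header, if any.
# Exits non-zero when the header is absent.
# Assumption: CORS handling covers the /info route.
cors_header() {
  curl -s -o /dev/null -D - -X OPTIONS \
    -H "Origin: $1" -H 'Access-Control-Request-Method: GET' \
    "$BASE/api/copilotkit/info" |
    grep -i '^access-control-allow-origin:'
}

# Check that URL $1 appears literally in the built assets.
probe_baked_url() { grep -rqF "$1" web/dist/assets; }
```

For example, `probe_static && probe_info && probe_run && echo ok` covers the first three probes. Call `cors_header` twice, once with an origin listed in `ALLOWED_ORIGINS` and once with an unlisted one, since only the pair shows that filtering works.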

## With real credentials

Run `ant apply agents environments` once, then `npm run dev`. Open http://localhost:5173, send a prompt that triggers a visual tool ("show me a growth projection for $500/month at 7%"), and confirm the chart renders inline.
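
If the chart does not appear, a headless turn can help separate a backend failure from a rendering failure. A minimal sketch: `live_turn` is a hypothetical helper, the backend's base URL is passed in, and it assumes a successful stream ends with the AG-UI `RUN_FINISHED` event:

```sh
# Hypothetical helper: run one live agent turn against the base URL in $1.
live_turn() {
  base=$1
  body='{"threadId":"t1","runId":"r1","messages":[{"id":"m1","role":"user","content":"hi"}],"state":{},"tools":[],"context":[],"forwardedProps":{}}'
  # Collect the whole SSE stream; fail if curl itself fails or times out.
  events=$(curl -sN --max-time 120 -X POST \
    -H 'Content-Type: application/json' -H 'Accept: text/event-stream' \
    -d "$body" "$base/api/copilotkit/agent/financial-assistant/run") || return 1
  # Print any RUN_ERROR lines to stderr and fail.
  if printf '%s\n' "$events" | grep 'RUN_ERROR' >&2; then
    return 1
  fi
  # Assumption: a successful run emits RUN_FINISHED.
  printf '%s\n' "$events" | grep -q 'RUN_FINISHED'
}
```

This only exercises the agent turn; the inline chart still has to be checked in the browser.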

## Gotchas

- Boot requires agent identity: either `claude-lock.json` (from `ant apply agents environments`) or the three `ANTHROPIC_*` ID env vars (`ANTHROPIC_ENVIRONMENT_ID`, `ANTHROPIC_AGENT_ID`, `ANTHROPIC_AGENT_VERSION`). With neither, boot fails on purpose.
- Static serving only activates when `web/dist` exists, so run `npm run build` before probing a server started with `npm start`.
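
Both gotchas can be checked before boot. A minimal sketch, assuming it runs from the demo's root, that `claude-lock.json` lives there, and that the three ID variables are the non-key ones in the stub command; `preflight` is a hypothetical helper, not the server's own check:

```sh
# Hypothetical helper: report missing prerequisites before `npm start`.
# Assumption: the current directory is the demo root and holds claude-lock.json.
preflight() {
  rc=0
  # Identity: the lock file, or else all three ID variables.
  if [ ! -f claude-lock.json ]; then
    if [ -z "${ANTHROPIC_ENVIRONMENT_ID:-}" ] ||
       [ -z "${ANTHROPIC_AGENT_ID:-}" ] ||
       [ -z "${ANTHROPIC_AGENT_VERSION:-}" ]; then
      echo "no agent identity: need claude-lock.json or all three ID vars" >&2
      rc=1
    fi
  fi
  # Static serving needs the built frontend.
  if [ ! -d web/dist ]; then
    echo "web/dist is missing: run npm run build" >&2
    rc=1
  fi
  return "$rc"
}
```

Variables set inline on the `npm start` line are not visible to `preflight`, so `export` them first and then run `preflight && npm start`.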
