# CLAUDE.md

A finance assistant chat app wiring a Claude Managed Agent to CopilotKit's self-hosted runtime over the AG-UI protocol. This file is the technical map: architecture, where the code is, design notes, and how to walk a user through setup.

## Architecture

```
browser (Vite + React)               server (Express)                   Anthropic
┌────────────────────┐  runtime API  ┌─────────────────┐  user.message  ┌──────────────────┐
│ CopilotKitProvider │ ────────────▶ │ CopilotSse-     │ ─────────────▶ │ Managed Agents   │
│  └─ CopilotChat    │               │  Runtime        │                │  session         │
│                    │  AG-UI events │  └─ Managed-    │  SSE w/ live   │  └─ financial-   │
│                    │ ◀──────────── │     AgentsAgent │ ◀───────────── │     assistant    │
└────────────────────┘               └─────────────────┘   previews     └──────────────────┘
```

Four pieces:

1. **A Claude Managed Agent.** One `financial-assistant` agent on `claude-fable-5` with the built-in toolset (bash, files, web search), so it can pull current rates and run real calculations in its own workspace. Anthropic hosts the agent loop and the container. Sessions keep the conversation state server-side, so each run only sends the newest user message.
2. **The upstream AG-UI adapter.** [`@ag-ui/claude-managed-agents`](https://www.npmjs.com/package/@ag-ui/claude-managed-agents) does the whole Managed Agents ↔ AG-UI translation: one AG-UI thread per managed session, live text previews via event delta streaming, tool activity as `TOOL_CALL_*` events, thinking as `REASONING_*` events, interrupts on disconnect, and a per-turn time cap. This repo contains no bridge code of its own.
3. **CopilotKit for the UI.** The adapter's `ManagedAgentsAgent` is a plain AG-UI `AbstractAgent`, registered in a self-hosted `CopilotSseRuntime` and rendered with the stock `CopilotChat` component. No custom chat code.
4. **Generative UI.** Four visual tools (payoff timeline, growth projection, budget breakdown, scenario comparison) are passed to the adapter as `backendTools`. The adapter registers them on each session, streams every call to the browser as `TOOL_CALL_*` events, and posts the handler's ack back to the session so the turn keeps flowing. CopilotKit's `useRenderTool` then mounts an interactive React component inline in the chat, with sliders that recompute the charts client-side.
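
The round trip in piece 4 can be sketched as follows. This is a minimal model of the behavior described above, not the adapter's code, and nothing like it needs to live in this repo. `VizTool`, `relayCall`, the tool name, and the argument names are hypothetical. The three event shapes are assumed to follow AG-UI's tool-call events, so check them against the protocol docs.

```typescript
// ASSUMPTION: hypothetical stand-in for one `backendTools` entry.
interface VizTool {
  name: string;
  description: string;
  handler: (input: unknown) => string;
}

// ASSUMPTION: trimmed versions of the AG-UI TOOL_CALL_* events.
type ToolEvent =
  | { type: "TOOL_CALL_START"; toolCallId: string; toolCallName: string }
  | { type: "TOOL_CALL_ARGS"; toolCallId: string; delta: string }
  | { type: "TOOL_CALL_END"; toolCallId: string };

// Hypothetical render-only tool: the handler ignores its input and just acks.
const growthProjection: VizTool = {
  name: "growth_projection",
  description: "Show an interactive growth projection chart.",
  handler: () => "rendered to the user",
};

// Hypothetical relay: emit the call for the browser, return the ack for the session.
function relayCall(
  tool: VizTool,
  toolCallId: string,
  args: unknown,
  emit: (e: ToolEvent) => void,
): string {
  emit({ type: "TOOL_CALL_START", toolCallId, toolCallName: tool.name });
  // One chunk here for brevity; a real stream may split the args across deltas.
  emit({ type: "TOOL_CALL_ARGS", toolCallId, delta: JSON.stringify(args) });
  emit({ type: "TOOL_CALL_END", toolCallId });
  return tool.handler(args);
}

const emitted: ToolEvent[] = [];
const ack = relayCall(
  growthProjection,
  "call-1",
  { monthly: 500, rate: 0.07, years: 20 },
  (e) => emitted.push(e),
);
```

The arguments travel to the browser in the events, while the session only gets the short ack back.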

## Where the interesting code is

| File | What it shows |
| --- | --- |
| `agents/financial-assistant.md`, `environments/financial-assistant.yaml` | The agent (frontmatter is the configuration, prose is the system prompt) and its container, as files for `ant apply` |
| `server/src/resources.ts` | `loadAgentIds()`: the agent (with version) and environment from `claude-lock.json`, or from `ANTHROPIC_ENVIRONMENT_ID`/`ANTHROPIC_AGENT_ID`/`ANTHROPIC_AGENT_VERSION` when the lockfile is absent |
| `server/src/index.ts` | The whole integration: a `ManagedAgentsAgent` in a self-hosted `CopilotSseRuntime` on Express, CORS from `ALLOWED_ORIGINS`, static serving of `web/dist` when built |
| `server/src/vizTools.ts` | The generative-UI tool contracts the agent sees, as the adapter's `backendTools` |
| `web/src/viz/renderers.tsx` | `useRenderTool` registrations mapping tool calls to React components |
| `web/src/viz/` | The interactive visuals: SVG charts, sliders, client-side finance math |
| `web/src/App.tsx` | The frontend: `CopilotKitProvider` + `CopilotChat` + viz renderers |
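
The lookup order in `loadAgentIds()` (lockfile first, env vars as the fallback) can be sketched like this. It is an illustration, not the contents of `resources.ts`: `resolveAgentIds`, the `AgentIds` field names, and the sample IDs are hypothetical, and parsing of `claude-lock.json` is left out. The three env vars are set together, and setting only some of them is a boot error.

```typescript
// Hypothetical field names for the resolved IDs.
interface AgentIds {
  environmentId: string;
  agentId: string;
  agentVersion: number; // the agent version is an integer
}

// Hypothetical helper. `fromLock` is undefined when claude-lock.json is absent.
function resolveAgentIds(
  fromLock: AgentIds | undefined,
  env: Record<string, string | undefined>,
): AgentIds {
  if (fromLock) return fromLock; // the lockfile wins when it exists

  const environmentId = env.ANTHROPIC_ENVIRONMENT_ID;
  const agentId = env.ANTHROPIC_AGENT_ID;
  const agentVersion = env.ANTHROPIC_AGENT_VERSION;
  // All three are needed: setting only some of them is a boot error.
  if (environmentId && agentId && agentVersion) {
    return { environmentId, agentId, agentVersion: Number(agentVersion) };
  }
  throw new Error("No agent configured");
}

// No lockfile, so the (made-up) env values are used.
const resolved = resolveAgentIds(undefined, {
  ANTHROPIC_ENVIRONMENT_ID: "env-example",
  ANTHROPIC_AGENT_ID: "agent-example",
  ANTHROPIC_AGENT_VERSION: "1",
});
```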

## Commands

- First run: `npm install`, then `ant apply --yes agents environments` once, then `npm run dev` (server on :8787, web on :5173). This needs ant 2.0 or later; pass `--yes` because you have no terminal to answer its confirmation prompt.
- After editing `agents/financial-assistant.md`, a bare `ant apply --yes` publishes the new agent version; restart the server to pin it.
- `npm run build` builds the frontend to `web/dist`. `npm start` runs the server without watch and serves `web/dist` if present.
- `npm run typecheck` covers both workspaces. There are no tests. Verify changes by running the app.

## Design notes

- `package.json` pins one `rxjs` version via `overrides` so the whole workspace shares a single copy: the AG-UI client and the CopilotKit runtime exchange RxJS observables, and two copies in the tree can break `instanceof` checks.
- The visual tools are render-only: their result is the rendering itself, so each `backendTools` handler ignores its input and returns a "rendered to the user" ack. The agent supplies starting numbers, and the sliders recompute everything client-side without another agent turn.
- The visual tools are defined only in `server/src/vizTools.ts`; `agents/financial-assistant.md` does not put them on the agent. The adapter registers them on each session as tool overrides (merged with the agent's own toolset), so changing a tool contract never requires re-provisioning.
- The adapter also emits `TOOL_CALL_*` events for built-in tool use (web_search, bash, file ops). The wildcard `useRenderTool` registration in `web/src/viz/renderers.tsx` renders each as a compact expandable activity row (`ToolActivity`).
- CopilotKit's runtime delivers tool args in version-dependent shapes: a typed object, an object with every number stringified, or an object whose nested arrays arrive as JSON strings. `web/src/viz/renderers.tsx` normalizes the structure and parses args through coercing zod schemas before mounting a component, because blindly spreading `props.parameters` breaks silently when the wire format shifts.
- The agent's system prompt tells it to call visual tools directly, never from inside repl scripts: a repl-wrapped custom tool call parks the session on the repl call itself, a state the adapter (0.0.1) reads as unanswerable and interrupts. Drop that prompt line once the adapter handles repl suspension.
- The thread-to-session store is the adapter's bounded in-memory default, wrapped in `index.ts` only to log each new session's Console trace URL. A server restart starts fresh sessions and does not delete the old ones. Fine for a demo, not for production; the adapter accepts a persistent `sessionStore` when threads must survive a restart.
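
The arg normalization note can be made concrete with a minimal sketch: unwrap JSON-encoded containers first, then coerce numbers, and refuse to mount on bad input. The repo uses zod schemas for the coercion step; this version swaps in hand-written checks to stay dependency-free. `unwrapJson`, `toNumber`, `parseBudgetArgs`, and the `income`/`items` fields are hypothetical.

```typescript
// Hypothetical arg shape for a budget breakdown component.
interface BudgetArgs {
  income: number;
  items: { label: string; amount: number }[];
}

// Recursively parse strings that hold a JSON array or object.
function unwrapJson(value: unknown): unknown {
  if (typeof value === "string") {
    const text = value.trim();
    if (!text.startsWith("[") && !text.startsWith("{")) return value;
    try {
      return unwrapJson(JSON.parse(text));
    } catch {
      return value; // not valid JSON, so keep it as plain text
    }
  }
  if (Array.isArray(value)) return value.map(unwrapJson);
  if (value !== null && typeof value === "object") {
    return Object.fromEntries(
      Object.entries(value).map(([k, v]) => [k, unwrapJson(v)]),
    );
  }
  return value;
}

// Accept 4000 or "4000"; reject blanks, NaN, and non-numeric text.
function toNumber(value: unknown): number | undefined {
  const n = typeof value === "string" && value.trim() !== "" ? Number(value) : value;
  return typeof n === "number" && Number.isFinite(n) ? n : undefined;
}

// Stand-in for a coercing zod schema: undefined means "do not mount".
function parseBudgetArgs(raw: unknown): BudgetArgs | undefined {
  const args = unwrapJson(raw) as { income?: unknown; items?: unknown } | null | undefined;
  const income = toNumber(args?.income);
  const rawItems = args?.items;
  if (income === undefined || !Array.isArray(rawItems)) return undefined;

  const items: BudgetArgs["items"] = [];
  for (const item of rawItems) {
    const amount = toNumber(item?.amount);
    if (typeof item?.label !== "string" || amount === undefined) return undefined;
    items.push({ label: item.label, amount });
  }
  return { income, items };
}

// The three wire shapes from the note, all carrying the same data.
const parsedShapes = [
  { income: 4000, items: [{ label: "rent", amount: 1500 }] },
  { income: "4000", items: [{ label: "rent", amount: "1500" }] },
  { income: 4000, items: '[{"label":"rent","amount":1500}]' },
].map(parseBudgetArgs);
```

Unwrapping runs before coercion because a stringified array hides its numeric fields until it is parsed.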

## Walking a user through setup

When the user asks to be walked through setting up this demo, go step by step, run the commands for them where possible, and check each result before moving on:

1. **Node version.** `node --version` must be 22 or newer.
2. **Credentials.** Either `ANTHROPIC_API_KEY` is set or an `ant auth login` profile exists. The account needs the Managed Agents beta, and `claude-fable-5` needs 30-day data retention on the org (not available under zero data retention).
3. **Install.** `npm install` from this directory (it is an npm workspace root).
4. **Provision.** `ant apply --yes agents environments`. This creates the cloud environment and the agent from `environments/` and `agents/` and writes their IDs to `claude-lock.json`. Re-running it changes nothing until one of those files changes. The command needs `ant auth login` or an exported `ANTHROPIC_API_KEY`; it does not read `.env`. If it prints `refusing to apply`, a resource was changed or archived in the Console: show the user the reason before reaching for `--force`.
5. **Run.** `npm run dev`, then open http://localhost:5173 and suggest a first prompt, for example: "If I invest $500/month at a 7% annual return, what will I have in 20 years?" Point out the Console trace URL the server logs per session.
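
To sanity-check the agent's answer to the sample prompt, the standard future-value-of-an-annuity formula gives a reference number. This sketch assumes end-of-month deposits and 7% as a nominal rate compounded monthly; the agent may state different assumptions and land on a different figure. `futureValue` is a hypothetical helper, not the math in `web/src/viz/`.

```typescript
// Hypothetical helper: FV = P * ((1 + r)^n - 1) / r
// ASSUMPTION: deposits at month end, r = annualRate / 12, n = years * 12.
function futureValue(monthly: number, annualRate: number, years: number): number {
  const r = annualRate / 12;
  const n = years * 12;
  if (r === 0) return monthly * n; // no growth, and avoids dividing by zero
  return (monthly * (Math.pow(1 + r, n) - 1)) / r;
}

const sampleAnswer = Math.round(futureValue(500, 0.07, 20)); // 260463
```

Of that total, $120,000 is deposits (240 payments of $500) and the rest is growth.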

Common failures:

- `No agent configured` at server boot: `ant apply agents environments` has not run in this directory (no `claude-lock.json` here), and the three `ANTHROPIC_*` ID env vars are not set.
- 403/404 from `ant apply`: the org lacks Managed Agents beta access, or the model is unavailable under the org's data retention policy. A 409 on the environment means `quickstart-copilot-kit-financial-assistant-env` already exists in the workspace: change `name` in `environments/financial-assistant.yaml`.
- `instanceof` errors mentioning Observable: duplicate `rxjs` copies. Reinstall from the workspace root so the `overrides` pin applies.
- Port conflicts: set `PORT` for the server, and in dev also update the proxy target in `web/vite.config.ts`, which points at :8787. Vite picks the next free port on its own, but then the printed URL changes.
- Chat errors in the browser with a healthy web server: check the server logs on :8787. The Vite dev proxy forwards `/api/copilotkit` there.
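
The `instanceof` failure comes from class identity: each installed copy of a package defines its own class object. A minimal sketch of the effect, with a hypothetical `loadCopy` standing in for loading `rxjs` from two different `node_modules` paths:

```typescript
// Hypothetical stand-in for a module load: every call defines a new class.
function loadCopy() {
  return class Observable {};
}

const ObservableA = loadCopy(); // e.g. the copy one package resolves
const ObservableB = loadCopy(); // e.g. the copy another package resolves

const produced = new ObservableA();
const matchesSameCopy = produced instanceof ObservableA; // true
const matchesOtherCopy = produced instanceof ObservableB; // false: same name, different class
```

`npm ls rxjs` from the workspace root shows which copies are installed.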
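
For a port conflict, the proxy target has to follow the server's `PORT`. A sketch of the relevant part of `web/vite.config.ts`, assuming the server was moved to a hypothetical port 9000; the real file may be laid out differently, and its plugins and other options are omitted here.

```typescript
import { defineConfig } from "vite";

export default defineConfig({
  server: {
    proxy: {
      // ASSUMPTION: the server runs with PORT=9000 (the default target is :8787).
      "/api/copilotkit": "http://localhost:9000",
    },
  },
});
```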
