# Finance assistant: Claude Managed Agents × CopilotKit

A chat app where a Claude Managed Agent acts as a personal finance assistant. Anthropic hosts the agent loop and its container, CopilotKit renders the chat, and replies stream token by token. When the agent wants to show numbers, it renders interactive charts (payoff timelines, growth projections, budget breakdowns, scenario comparisons) inline in the conversation.

The fastest way to get running, from this directory:

```sh
claude "walk me through setting up this demo"
```

Claude Code reads this project's [CLAUDE.md](CLAUDE.md) and walks you through prerequisites, provisioning, and the first conversation. Prefer to do it by hand? Read on.

## Prerequisites

- Node 22 or newer.
- The [`ant` CLI](https://platform.claude.com/docs/en/cli-sdks-libraries/cli/quickstart) 2.0 or later (`brew install anthropics/tap/ant`), which provisions the agent.
- Anthropic API credentials with the Managed Agents beta: either `ANTHROPIC_API_KEY` exported in your shell or an `ant auth login` profile. The SDK and the CLI pick up either one automatically.
- An org with 30-day data retention. `claude-fable-5` is not available under zero data retention.
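
The locally checkable items can be scripted. This is a minimal sketch: `major_at_least` is a hypothetical helper, and the script only confirms that `ant` is on `PATH`, not its version, your login profile, or your org's retention setting.

```sh
# Hypothetical helper: succeeds when a version string such as "v22.4.1"
# has a major version of at least $2.
major_at_least() {
  v=${1#v}                              # drop the leading "v"
  [ "${v%%.*}" -ge "$2" ] 2>/dev/null   # compare the part before the first dot
}

major_at_least "$(node --version 2>/dev/null)" 22 || echo "need Node 22 or newer"
command -v ant >/dev/null || echo "ant CLI not found on PATH"
[ -n "${ANTHROPIC_API_KEY:-}" ] || echo "ANTHROPIC_API_KEY unset: fine only if you ran 'ant auth login'"
```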

## Commands

```sh
npm install                     # install all workspaces
ant apply agents environments   # one time: creates the environment + agent, records their IDs in claude-lock.json
npm run dev                     # dev servers: runtime on :8787, web app on :5173
```

Open http://localhost:5173 and ask:

> If I invest $500/month at a 7% annual return, what will I have in 20 years?

Follow-up questions keep their context: each chat thread maps to one managed session, so the agent remembers the conversation. The server logs a Console trace URL per session; open it next to the chat to watch the raw agent activity.
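
To sanity-check the agent's answer to the sample question, here is a rough sketch of the standard future-value formula for a series of equal deposits. It assumes end-of-month deposits and a monthly rate of one twelfth of the annual rate; `future_value` is a hypothetical helper, not part of the app.

```sh
# Hypothetical helper: future_value <monthly deposit> <annual rate %, nonzero> <years>
# Assumes end-of-month deposits and monthly compounding at rate / 12.
future_value() {
  awk -v p="$1" -v r="$2" -v y="$3" 'BEGIN {
    i = r / 100 / 12   # monthly rate
    n = y * 12         # number of deposits
    printf "%.0f\n", p * ((1 + i) ^ n - 1) / i
  }'
}

future_value 500 7 20   # prints 260463
```

The agent may land on a somewhat different figure if it assumes start-of-month deposits or treats 7% as an effective annual rate.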

The other commands:

```sh
npm run build              # build the frontend to web/dist
npm start                  # production server: API + built frontend on one port
npm run typecheck          # typecheck both workspaces
ant apply                  # after editing agents/ or environments/: publish the change
```

[`ant apply`](https://platform.claude.com/docs/en/cli-sdks-libraries/cli/apply) creates two persistent resources from files:

- The agent, from [`agents/financial-assistant.md`](agents/financial-assistant.md). The frontmatter is the configuration and the prose is the system prompt.
- The environment (the agent's container), from [`environments/financial-assistant.yaml`](environments/financial-assistant.yaml).

It records both IDs and the agent's version in `claude-lock.json`, which the server reads at boot. Agents are created once and referenced by ID on every session, so you only rerun `ant apply` to change a definition: edit the file, run a bare `ant apply` (it reconciles every file the lockfile tracks and publishes a new version of the same agent), and restart the server, which pins sessions to the lockfile's version.

This repository ignores `claude-lock.json`, since every reader creates their own resources. In a project of your own, commit it.
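
Forgetting the restart is the easy mistake in that loop. One possible guard is sketched here: `republish` is a hypothetical wrapper, and it assumes `ant apply` leaves the lockfile byte-for-byte untouched when there is nothing new to publish.

```sh
# Hypothetical wrapper: run from this directory after editing agents/ or environments/.
republish() {
  before=$(cksum < claude-lock.json)
  ant apply || return 1
  after=$(cksum < claude-lock.json)
  # Assumption: the lockfile changes only when something new was published.
  if [ "$before" = "$after" ]; then
    echo "lockfile unchanged: no restart needed"
  else
    echo "lockfile changed: restart the server"
  fi
}
```

Comparing checksums avoids depending on the lockfile's internal field names.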

## Security posture

The chat endpoint has no auth, so the agent and environment definitions keep the blast radius small:

- The environment's container has no outbound network (`networking: limited` with an empty `allowed_hosts`). Bash and files still work for calculations. Add hosts to `allowed_hosts` in `environments/financial-assistant.yaml` if your agent needs to reach specific APIs.
- `web_fetch` is disabled. Fetching arbitrary URLs is the classic path for injected instructions to reach the model, and the tool has no domain allowlist. `web_search` stays on for current rates and limits.
- The deployed runtime spends your API credits on every message. Before sharing it, set `ALLOWED_ORIGINS`, keep the URL private, or put auth in front. CORS only restricts browsers, so `ALLOWED_ORIGINS` alone does not stop scripted clients.
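
To see which origin a running server accepts, you can send it a CORS preflight. This sketch assumes the server answers `OPTIONS` with the standard `Access-Control-Allow-Origin` header; `allowed_origin` and the example origin are hypothetical.

```sh
# Hypothetical helper: allowed_origin <url> <origin>
# Sends a preflight and prints the Access-Control-Allow-Origin value, or nothing if absent.
# Assumption: the server replies to OPTIONS with standard CORS headers.
allowed_origin() {
  curl -s -o /dev/null -D - -X OPTIONS \
    -H "Origin: $2" \
    -H "Access-Control-Request-Method: POST" \
    "$1" |
    tr -d '\r' |
    awk 'tolower($1) == "access-control-allow-origin:" { print $2 }'
}

# Example (hypothetical origin):
#   allowed_origin http://localhost:8787/api/copilotkit https://stranger.example.com
```

If an origin you never listed comes back, or the value is `*`, the allowlist is probably not in effect.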

## Configuration

All configuration comes from environment variables. Copy `.env.example` to `.env` for local overrides.

| Variable | Where | Default | What it does |
| --- | --- | --- | --- |
| `ANTHROPIC_API_KEY` | server | `ant auth login` profile | API credentials |
| `ANTHROPIC_ENVIRONMENT_ID` | server | read from `claude-lock.json` | Environment ID for platforms without a persistent disk |
| `ANTHROPIC_AGENT_ID` | server | read from `claude-lock.json` | Agent ID, set together with `ANTHROPIC_ENVIRONMENT_ID` and `ANTHROPIC_AGENT_VERSION` |
| `ANTHROPIC_AGENT_VERSION` | server | read from `claude-lock.json` | Agent version (integer) |
| `PORT` | server | `8787` | Runtime port |
| `ALLOWED_ORIGINS` | server | allow all | Comma-separated CORS origins |
| `VITE_COPILOT_RUNTIME_URL` | web build | `/api/copilotkit` | Runtime URL when the frontend is hosted separately |

The server prints the agent ID, agent version, and environment ID at startup, and `claude-lock.json` holds the same values, ready to paste into a deployment platform's env config. The three matching variables take effect only when the lockfile is absent, and setting only some of them is a boot error.
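
That precedence can be sketched as a pre-deploy check. `id_source` is a hypothetical helper, not the server's code. It checks for `claude-lock.json` in the directory you run it from, and having neither source is a boot failure.

```sh
# Hypothetical helper: reports where the agent IDs would come from.
id_source() {
  # The variables count only when the lockfile is absent.
  if [ -f claude-lock.json ]; then
    echo "lockfile"
    return 0
  fi

  count=0   # how many of the three variables are non-empty
  for value in "${ANTHROPIC_ENVIRONMENT_ID:-}" "${ANTHROPIC_AGENT_ID:-}" "${ANTHROPIC_AGENT_VERSION:-}"; do
    if [ -n "$value" ]; then count=$((count + 1)); fi
  done

  case $count in
    3) echo "env" ;;
    0) echo "missing"; return 1 ;;   # no lockfile and no variables: boot failure
    *) echo "partial"; return 1 ;;   # only some set: the boot error
  esac
}
```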

## Deployment

The app is two pieces: a static frontend (`web/dist`) and a Node server that streams SSE. Deploy them together or apart.

**Single process** (Railway, Render, Fly.io, a VPS, any Docker host):

```sh
npm install && npm run build && npm start
```

One port serves both the API and the built frontend. Set `ANTHROPIC_API_KEY`, `ANTHROPIC_ENVIRONMENT_ID`, `ANTHROPIC_AGENT_ID`, and `ANTHROPIC_AGENT_VERSION`.
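
A start script can fail fast on a missing variable instead of discovering it after the build. A minimal sketch, assuming a host with no `claude-lock.json` and no `ant auth login` profile; `deploy_single` is a hypothetical name.

```sh
# Hypothetical wrapper. The ( ) body is a subshell, so a failed check
# aborts the function without closing your shell.
deploy_single() (
  # Assumption: no lockfile or login profile on this host, so all four are required.
  : "${ANTHROPIC_API_KEY:?is not set}"
  : "${ANTHROPIC_ENVIRONMENT_ID:?is not set}"
  : "${ANTHROPIC_AGENT_ID:?is not set}"
  : "${ANTHROPIC_AGENT_VERSION:?is not set}"
  export ANTHROPIC_API_KEY ANTHROPIC_ENVIRONMENT_ID ANTHROPIC_AGENT_ID ANTHROPIC_AGENT_VERSION

  npm install && npm run build && npm start
)
```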

**Split** (frontend on Vercel, Netlify, or Cloudflare Pages, server on any Node host):

1. Build the frontend with `VITE_COPILOT_RUNTIME_URL` pointing at your server's `/api/copilotkit` and deploy `web/dist` as a static site.
2. Run the server with `ALLOWED_ORIGINS` set to the frontend's origin.
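
The two steps above can be sketched as a pair of helpers, each pointing one half at the other. The function names and the `example.com` hosts are hypothetical, and the sketch assumes `npm start` is also how you run the server on its own.

```sh
# Hypothetical helper: build_frontend <server base URL>
# Vite inlines VITE_* values at build time, so rebuild if the server URL changes.
build_frontend() {
  VITE_COPILOT_RUNTIME_URL="${1%/}/api/copilotkit" npm run build
}

# Hypothetical helper: run_server <frontend origin, no path or trailing slash>
# Assumption: npm start also serves the API-only case.
run_server() {
  ALLOWED_ORIGINS="$1" npm start
}

# Example (hypothetical hosts):
#   build_frontend https://api.example.com   # then deploy web/dist
#   run_server https://app.example.com       # on the Node host
```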

Platform notes:

- A single agent turn can run for minutes (the agent runs bash and web searches in its workspace), and the reply streams over SSE. The server caps each turn at 5 minutes, so on serverless platforms raise the function's max duration to cover that. Platforms that buffer responses or cap requests at a few seconds can host the frontend but not the runtime.
- The server keeps the thread-to-session map in memory, so every restart or serverless cold start begins with fresh sessions. Fine for a demo, not for production.
- Cloudflare Workers does not run this Express server. Host the frontend on Cloudflare Pages and the server on a Node platform.
- The deployed runtime endpoint has no auth and every message spends your API credits. See [Security posture](#security-posture).
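
One rough way to tell whether a platform buffers the stream is to timestamp each line as it arrives. `stamp_lines` is a hypothetical helper, and the sketch assumes you copy a real chat request from your browser's network tab ("Copy as cURL") rather than writing the request body by hand.

```sh
# Hypothetical helper: prefixes each stdin line with the Unix time it was read.
stamp_lines() {
  while IFS= read -r line; do
    printf '%s %s\n' "$(date +%s)" "$line"
  done
}

# Assumption: <copied arguments> come from "Copy as cURL".
# -N turns off curl's own output buffering.
#   curl -sN <copied arguments> | stamp_lines
```

Timestamps spread across the turn suggest the stream is passing through. A long pause followed by one burst suggests something in the path is buffering. The replayed request is a real message and is billed like one.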

## Architecture

The upstream [`@ag-ui/claude-managed-agents`](https://www.npmjs.com/package/@ag-ui/claude-managed-agents) package handles the Managed Agents ↔ AG-UI translation: the one-to-one mapping of AG-UI threads to managed sessions, token streaming, tool activity, interrupts, and turn time caps all live there. This repo wires that adapter into a self-hosted CopilotKit runtime and renders the visual tools.

See [CLAUDE.md](CLAUDE.md) for the architecture diagram, a map of where the interesting code is, and the design notes.
